# Build for Claude
Source: https://claude.com/docs/build/overview

Build a plugin people use inside Claude: an MCP connector to your product, skills for your workflows, optional MCP Apps UI, and a listing in the directory.

To bring your product or workflow into Claude, you build a [plugin](/docs/plugins/build): a package people add once and then use on claude.ai, in the desktop and mobile apps, in Cowork, and in Claude Code. A plugin can combine any of the following pieces, and one piece alone is enough for a complete plugin:

* **[An MCP connector](/docs/connectors/building/index)**: include one when Claude needs to reach your product or data. It points at an MCP server that you build and host
* **[Skills](/docs/skills/how-to)**: include them to teach Claude your workflows, such as the sequence of steps, the defaults, and what good output looks like
* **[An MCP App](/docs/connectors/building/mcp-apps/getting-started)**: include one when you want the connector to show interactive UI in the conversation
* **Commands and agents**: include commands for named actions and agents for specialists Claude can delegate to. [Plugin structure and testing](/docs/plugins/build) covers both
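
As a minimal sketch of how these pieces combine, the script below writes a skills-only plugin and then the same plugin with an MCP connector added. The file paths (`.claude-plugin/plugin.json`, `skills/<name>/SKILL.md`, `.mcp.json`) and their fields are assumptions based on Claude Code's plugin conventions, so check them against [Plugin structure and testing](/docs/plugins/build). The `scaffold_plugin` helper, the plugin and skill names, and the server URL are hypothetical.

```python
import json
import tempfile
from pathlib import Path

# Hypothetical skill: YAML frontmatter followed by the instructions.
SKILL = """---
name: weekly-report
description: Draft the weekly status report. Use when asked for a weekly update.
---

1. Collect the items closed this week.
2. Group them by project.
3. Keep the summary under 200 words."""


def scaffold_plugin(root, name, mcp_url=None):
    """Hypothetical helper: write a plugin folder, return its sorted file list."""
    # Assumed layout and manifest fields; confirm them in the plugin docs.
    manifest = {"name": name, "version": "0.1.0", "description": "Example plugin"}
    files = {
        ".claude-plugin/plugin.json": json.dumps(manifest, indent=2),
        "skills/weekly-report/SKILL.md": SKILL,
    }
    if mcp_url:
        # The connector only points at a server that you build and host.
        servers = {"mcpServers": {name: {"type": "http", "url": mcp_url}}}
        files[".mcp.json"] = json.dumps(servers, indent=2)

    for relative_path, text in files.items():
        path = Path(root) / name / relative_path
        path.parent.mkdir(parents=True, exist_ok=True)
        path.write_text(text + "\n", encoding="utf-8")
    return sorted(files)


with tempfile.TemporaryDirectory() as root:
    # Hypothetical names and URL.
    skills_only = scaffold_plugin(root, "acme-skills")
    with_connector = scaffold_plugin(root, "acme-full", "https://mcp.example.com/mcp")

print(skills_only)
print(with_connector)
```

In this sketch, the connector adds only a reference to the server; the server's code stays wherever you host it.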

When the plugin is ready, you can [submit it](/docs/directory/publish) to Anthropic's directory at [claude.ai/directory](https://claude.ai/directory), the catalog inside Claude where people find and add plugins and connectors. Once it's listed, people on Free, Pro, Max, Ultra, Team, and Enterprise plans can add it on claude.ai. Anthropic checks each submission before listing it, and you don't need to apply to a partner program first.

## Choose a starting page

> **[Build a plugin](/docs/plugins/build)**
>
> Lay out the plugin folder and manifest, write the skills, reference your MCP server, and test the plugin in Claude.

> **[Write skills](/docs/skills/how-to)**
>
> Teach Claude your workflows: the SKILL.md frontmatter, the instructions, reference files, and scripts.

> **[Build an MCP server](/docs/connectors/building/index)**
>
> Give the plugin access to your product or data: implement the server, set up authentication for Claude's clients, and test it.

> **[Add interactive UI](/docs/connectors/building/mcp-apps/getting-started)**
>
> Have your MCP server show interactive components in the conversation with MCP Apps. Optional.

> **[Submit your plugin or MCP server](/docs/directory/publish)**
>
> List it in Anthropic's directory so anyone can add it. Learn who can submit, what review involves, and the developer portal steps. Submit your MCP server as a connector too, even when your plugin already references it.

> [!NOTE]
>
> * If you want to connect a tool or install a plugin for yourself, see the [Customize](/docs/extend/overview) tab
> * If you're not sure whether your plugin needs an MCP server at all, see [Decide what to include in your plugin](/docs/connectors/building/what-to-build)
> * If you're distributing only inside your organization, see [Roll out a plugin to your whole organization](/docs/plugins/org-rollout)
> * If you're building only for Claude Code's terminal and IDE users, see the [Claude Code plugin docs](https://code.claude.com/docs/en/plugins/create), which cover what that surface alone supports

## Steps to build and publish a plugin

Building and publishing a plugin follows these steps in order:

1. **Lay out the plugin**: create the folder and manifest and reference any MCP server it uses. Start with [Build your first plugin](/docs/plugins/quickstart) if you haven't made one before, or [Plugin structure and testing](/docs/plugins/build) for the full layout. Chat, Cowork, and Claude Code each load different parts of a plugin, so check [Plugin feature support across platforms](/docs/plugins/platform-support) before you commit to a design.
2. **Write the skills**: teach Claude your workflows in `SKILL.md` files inside the plugin. [Create a skill](/docs/skills/how-to) covers the frontmatter, the instructions, reference files, and scripts.
3. **Build the MCP server**: if the plugin needs to reach your product or data, implement the server, get authentication right for Claude's clients, and test it against Claude. Start with [Build an MCP server for Claude](/docs/connectors/building/index), or with [Build your first MCP server for Claude](/docs/connectors/building/quickstart) if you haven't written one before. A local server can also be packaged as a [desktop extension](/docs/connectors/building/mcpb).
4. **Add interactive UI**: if you want your server to show interactive components in the conversation, build them with [MCP Apps](/docs/connectors/building/mcp-apps/getting-started). This step is optional.
5. **Test it**: try the plugin in Claude before you publish it. [Test the plugin on each surface](/docs/plugins/build#test-the-plugin-on-each-surface) covers claude.ai, Cowork, and Claude Code, and [Test your MCP server](/docs/connectors/building/testing) covers adding your server as a custom connector.
6. **Publish**: submit the plugin to the directory, submit its MCP server as a connector, and maintain the listing. Start with [Publish to the directory](/docs/directory/publish).
7. **Measure**: after people have it, [see whether they use it](#measure-usage-of-what-you-built).
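
To give a sense of what the server in step 3 does, here is a minimal sketch of the tool-handling core, assuming the JSON-RPC 2.0 `tools/list` and `tools/call` messages from the Model Context Protocol specification. The `get_order_status` tool, its data, and the `handle` function are hypothetical. The sketch leaves out the initialization handshake, notifications, the transport, and authentication, all of which a real server needs.

```python
import json

# Hypothetical product data that Claude should be able to reach.
ORDERS = {"A-100": "shipped"}

# Hypothetical tool; inputSchema is a JSON Schema describing its arguments.
TOOLS = [{
    "name": "get_order_status",
    "description": "Look up the status of an order by its ID.",
    "inputSchema": {
        "type": "object",
        "properties": {"order_id": {"type": "string"}},
        "required": ["order_id"],
    },
}]


def handle(message):
    """Hypothetical handler: answer one JSON-RPC request with a JSON reply."""
    request = json.loads(message)
    reply = {"jsonrpc": "2.0", "id": request["id"]}
    params = request.get("params", {})

    if request["method"] == "tools/list":
        reply["result"] = {"tools": TOOLS}
    elif request["method"] != "tools/call":
        reply["error"] = {"code": -32601, "message": "Method not found"}
    elif params.get("name") != "get_order_status":
        reply["error"] = {"code": -32602, "message": "Unknown tool"}
    else:
        order_id = params.get("arguments", {}).get("order_id")
        status = ORDERS.get(order_id)
        # A failed lookup goes in the result, so the model can read it and adjust.
        reply["result"] = {
            "content": [{"type": "text", "text": status or f"No order {order_id}"}],
            "isError": status is None,
        }
    return json.dumps(reply)


call = {
    "jsonrpc": "2.0",
    "id": 1,
    "method": "tools/call",
    "params": {"name": "get_order_status", "arguments": {"order_id": "A-100"}},
}
print(handle(json.dumps(call)))
```

In practice, you would usually let an MCP SDK handle these messages and write only the tool logic yourself.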

### Tools that help you build and check a plugin

Most of the tooling for building and checking a plugin lives in [Claude Code](https://code.claude.com/docs/en/overview), Anthropic's command-line coding tool. You don't need it to use plugins, but you'll want it to build one: it validates your plugin folder, runs evals, and loads a plugin from a local folder so you can try it before you push. If you don't have it yet, [install Claude Code](https://code.claude.com/docs/en/setup) first. These are the tools to know:

* **[`claude plugin validate`](https://code.claude.com/docs/en/plugins/cli-reference#plugin-validate)**: run in your terminal to check the manifest and component files before you push
* **[`claude --plugin-dir`](https://code.claude.com/docs/en/plugins/create#load-a-directory-or-archive-for-one-session)**: start Claude Code with your plugin loaded from a local folder, so you can try its skills and commands before it's in a repository
* **[`claude plugin eval`](https://code.claude.com/docs/en/plugin-evals)**: run eval cases you write and compare Claude's results with and without your plugin. Each run is a real model call that counts against your plan's usage or your API bill
* **[`/skill-doctor`](https://code.claude.com/docs/en/skills#find-unused-skills)**: in a Claude Code session, see what each installed skill costs in context and how often Claude has invoked it
* **[`skill-creator`](/docs/skills/how-to#measure-whether-the-skill-improves-the-output)**: a skill from Anthropic that drafts a skill with you and runs it on test prompts; available in claude.ai and Claude Code
* **[`plugin-dev`](https://github.com/anthropics/claude-plugins-official/tree/main/plugins/plugin-dev)** and **[`mcp-server-dev`](https://github.com/anthropics/claude-plugins-official/tree/main/plugins/mcp-server-dev)**: Claude Code plugins from Anthropic; their skills guide Claude through building a plugin or an MCP server with you
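
The first two tools can form a short local loop: validate the folder, then try it in a session. The script below is a minimal sketch of that loop. It assumes that both commands take the plugin folder as an argument and that `claude plugin validate` exits with a nonzero status when it finds errors; confirm both in the CLI reference. The `check_plugin` helper and the script name are hypothetical.

```python
import subprocess
import sys


def check_plugin(plugin_dir, run=subprocess.run):
    """Hypothetical helper: validate a plugin, then load it in Claude Code."""
    try:
        # Assumption: validate takes the plugin folder as its argument.
        result = run(["claude", "plugin", "validate", plugin_dir])
    except FileNotFoundError:
        print("Claude Code is not on PATH; install it first.")
        return False

    # Assumption: a nonzero exit status means validation found errors.
    if result.returncode != 0:
        print("Fix the reported errors, then run this again.")
        return False

    # Start a session with the plugin loaded from the local folder.
    run(["claude", "--plugin-dir", plugin_dir])
    return True


if __name__ == "__main__" and len(sys.argv) == 2:
    sys.exit(0 if check_plugin(sys.argv[1]) else 1)
```

For example, save it as `check_plugin.py` and run `python check_plugin.py ./my-plugin`. The loop leaves out `claude plugin eval` on purpose, because each eval run is a real model call that counts against your usage.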

## Measure usage of what you built

Usage figures for a directory listing are in the developer portal. For a plugin you distribute yourself or inside your organization, they're in Claude Code or on the plugin's page in claude.ai. Each of these pages covers one case:

* **A plugin listed in the directory**: [How a published plugin is used](/docs/connectors/building/after-publishing#track-published-plugin-usage) covers installs, versions, how often each skill and MCP server runs, and error rates
* **A connector listed in the directory**: [Manage your directory listing](/docs/connectors/building/managing-your-listing#server-health-and-usage-metrics) covers the dashboard's server health, usage by product and by tool, and error breakdown
* **A plugin you rolled out to your organization's Claude Code users**: [Measure and evaluate plugins](https://code.claude.com/docs/en/plugins/measure) covers what a plugin costs in context, whether it's used, and the OpenTelemetry events that answer organization-wide questions
* **A plugin or skill used inside your organization on claude.ai**: [How a plugin is used in your organization](/docs/plugins/overview#track-plugin-usage-in-your-organization) covers the adoption and activity figures on a plugin's page in claude.ai

## Next steps

* [Build your first plugin](/docs/plugins/quickstart): build a small example plugin, test it, and push it to GitHub, so you're ready to submit your own
* [Plugin structure and testing](/docs/plugins/build): the folder layout, manifest, skills, MCP server reference, and testing
* [Build an MCP server for Claude](/docs/connectors/building/index): implement the server, authentication, and testing against Claude
* [Decide what to include in your plugin](/docs/connectors/building/what-to-build): decide whether your plugin needs an MCP server, commands, agents, or UI